# Road trip planner (Claude Managed Agents + Next.js)

A Next.js chat built directly on a Managed Agent session: there is no chat
framework, and the event log is the app state. It teaches session event
streaming (`event_deltas`), vault credential `injection_location`, per-session
`agent_with_overrides`, and `multiagent` coordinator rosters. The planner
calls the National Park Service and Windy APIs with keys it never holds,
then hands its draft to a second agent for a quick critique. That second
agent is an Opus reviewer running as a session thread.

## When the user asks to set this up, run it, or debug it

1. **Invoke `/claude-api` first.** It loads the Managed Agents API reference
   (agents, environments, sessions, events, vaults, credentials, webhooks).
   Use it as the source of truth for any SDK call you write or edit here.
   Don't guess field names.
2. **Read [`./skill.md`](./skill.md)** and walk the user through it in order.
   It has the key signups, the provisioning step, a pointer to the four
   README steps, and the debugging table.
3. The files worth reading before changing anything are
   `src/lib/use-managed-agent-session.ts` (the client runtime: one
   EventSource, the SDK accumulator, the re-sync-on-connect habit),
   `agents/setup.sh` (where each credential's `injection_location` is set),
   and `agents/roadtrip-planner.md` (the planner prompt and the `multiagent`
   roster, which names `agents/plan-reviewer.md` by path).
   `src/lib/transcript.ts` is the one fold both first paint and live
   streaming render through. `src/lib/client.ts` holds `ownedSession()`, the
   check every route runs on the session cookie.

Provisioning is `./agents/setup.sh` (ant 2.0 or later, `jq`): it runs
`ant apply --yes agents environments vaults`, which creates the environment,
vault, reviewer, and planner from those directories and records their IDs in
`claude-lock.json` (read by `src/lib/resources.ts`), then adds the two vendor
keys to the vault as credentials, skipping any the vault already holds. On
re-runs, `ant apply` publishes file edits onto the same resources. If it prints
`refusing to apply`, a resource was changed or archived in the Console: show
the user the reason before reaching for `--force`. A new resource is one more
file in `agents/`, `environments/`, `vaults/`, or `memory_stores/` (add that
directory to the apply line), one more getter in `src/lib/resources.ts`, and
one more `archive` line in `agents/teardown.sh`.

## Invariants to preserve when editing

- The stream is a tail, not a replay, and previews are never persisted: every
  EventSource (re)connect re-fetches the event log (via `/api/session`)
  before trusting the tail. Do not "optimize" that fetch away. It is the
  only thing that recovers events missed while disconnected.
- Previews are speculative. The accumulator's snapshot retires when the
  buffered `agent.message` with the same id lands in the log, an orphan
  `event_delta` (one seen after attaching mid-generation) is dropped, and an
  errored `span.model_request_end` discards the open snapshot.
- One fold (`transcript.ts`) renders both history and live state. If a new
  event type should render, it goes in the fold, not in a second mapping.
- Every route that takes the session cookie goes through `ownedSession()`
  before any other API call, and refuses when it returns null. The cookie is
  browser input and the server's credentials can see every session in the
  workspace. A new route that touches a session uses it too.
- `src/proxy.ts` gates every `/api/*` route: `Host` must be loopback or in
  `ALLOWED_HOSTS`, and `Origin` must match `Host`. The routes spend the
  server's credentials with no login, so a new route goes under `/api/` to
  stay behind it.
- The `model` override is checked against `src/lib/models.ts` on the server.
  The picker and the check share that one list.
- `web_search` and `web_fetch` stay disabled on the agent. With them on, the
  model answers from the open web and the vault demo proves nothing.
- The reviewer stays tool-free: its toolset is deny-by-default
  (`default_config: {enabled: false}`), and the prompt says the same. The
  review must come from the draft alone. A poisoned draft must have no tool
  to reach, and the rail must not fill with a second agent's curls.
- The handoff is prompt-triggered. The planner's "Review step" prompt
  section decides when to message the reviewer. The user never asks and the
  app sends nothing. Weaken that section and README step 4 silently
  disappears.
- The environment's `allowed_hosts` and each credential's `allowed_hosts`
  both list the vendor host, as exact hosts with no wildcards. Drop either
  one and the vendor calls fail, in a different way for each list.
- The header's model picker shows `session.agent.model` from the API
  response, never client state. An override must be visible in the resolved
  agent snapshot, or the demo proves nothing.
- Secrets reach the vault through the heredocs in `agents/setup.sh` and
  nowhere else. Never write a vendor key into a YAML or agent file
  (`ant apply` sends those whole) or pass one as a CLI flag.
- No database. If a change needs one, it does not belong in this quickstart.
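
The re-sync-on-connect invariant can be sketched as below. This is not the
code in `use-managed-agent-session.ts`: `createResync`, `mergeById`,
`fetchLog` (standing in for the `/api/session` call), and the event shape are
hypothetical, and it handles persisted events only, not previews.

```typescript
// ASSUMPTION: hypothetical minimal shape of a persisted event.
type LogEvent = { id: string; type: string };

// Append tail events the log does not already contain.
function mergeById(log: LogEvent[], tail: LogEvent[]): LogEvent[] {
  const seen = new Set(log.map((e) => e.id));
  return log.concat(tail.filter((e) => !seen.has(e.id)));
}

// Hypothetical helper; fetchLog stands in for the /api/session call.
function createResync(
  fetchLog: () => Promise<LogEvent[]>,
  render: (log: LogEvent[]) => void,
) {
  let log: LogEvent[] = [];
  let held: LogEvent[] = []; // tail events that arrive mid-fetch
  let synced = false;
  let connection = 0;

  return {
    // Call on every open, including automatic reconnects.
    async onOpen(): Promise<void> {
      const mine = ++connection;
      synced = false;
      held = [];
      const fresh = await fetchLog();
      if (mine !== connection) return; // a newer connect superseded this one
      log = mergeById(fresh, held);
      synced = true;
      render(log);
    },
    onEvent(event: LogEvent): void {
      if (!synced) {
        held.push(event); // the tail is not trusted until the log is fetched
        return;
      }
      log = mergeById(log, [event]);
      render(log);
    },
  };
}
```

EventSource fires `open` again after each automatic reconnect, so calling
`onOpen()` from that handler covers both first paint and resume. The caller
should catch a rejected `onOpen()`.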
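
A minimal sketch of the three preview rules expressed as one fold. It is not
the SDK accumulator or `transcript.ts`: the `requestErrored`, `fold` and
`State` names are hypothetical. Take real field names from `/claude-api`.

```typescript
// Simplified event payloads.
type StreamEvent =
  | { type: "event_start"; event: { id: string } } // opens a preview
  | { type: "event_delta"; event_id: string; delta: { content: { text: string } } }
  | { type: "agent.message"; id: string; content: { text: string }[] }
  | { type: "span.model_request_end" };

// Hypothetical helper: true when the model request errored.
declare function requestErrored(event: StreamEvent): boolean;

type State = {
  messages: { id: string; text: string }[];
  preview: { id: string; text: string } | null;
};

const initial: State = { messages: [], preview: null };

function fold(state: State, event: StreamEvent): State {
  switch (event.type) {
    case "event_start":
      return { ...state, preview: { id: event.event.id, text: "" } };
    case "event_delta":
      // Orphan delta (no matching open snapshot): drop it.
      if (!state.preview || state.preview.id !== event.event_id) return state;
      return {
        ...state,
        preview: {
          id: event.event_id,
          text: state.preview.text + event.delta.content.text,
        },
      };
    case "agent.message":
      // The persisted message retires the snapshot with the same id.
      return {
        messages: state.messages.concat({
          id: event.id,
          text: event.content.map((block) => block.text).join(""),
        }),
        preview: state.preview?.id === event.id ? null : state.preview,
      };
    case "span.model_request_end":
      // An errored request discards the open snapshot.
      return requestErrored(event) ? { ...state, preview: null } : state;
  }
}
```

History renders as `events.reduce(fold, initial)` and each live event as
`fold(state, event)`, so the two paths cannot drift apart.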
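
A minimal sketch of the check-first ordering for session routes. The
`withOwnedSession` wrapper, the `check` parameter (standing in for
`ownedSession()`, whose real signature is in `src/lib/client.ts`), and the
reply shape are all assumptions.

```typescript
// ASSUMPTION: hypothetical minimal types.
type Session = { id: string };
type Reply = { status: number; body: string };

// Hypothetical wrapper; `check` stands in for ownedSession().
async function withOwnedSession(
  cookie: string | undefined,
  check: (sessionId: string) => Promise<Session | null>,
  handler: (session: Session) => Promise<Reply>,
): Promise<Reply> {
  // The cookie is browser input: verify it before any other API call.
  const session = cookie ? await check(cookie) : null;
  // 403, as the stream, chat, and interrupt routes answer.
  if (session === null) return { status: 403, body: "no such session" };
  return handler(session);
}
```

The handler receives the checked session rather than the raw cookie, which
makes it harder to skip the check by accident.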
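
The `Host` and `Origin` gate can be sketched as a pure predicate over a
request that carries an `Origin`. The `requestAllowed` name is this sketch's
own; `src/proxy.ts` is the source of truth.

```typescript
// Loopback names.
const LOOPBACK = ["localhost", "127.0.0.1", "[::1]"];

// Hypothetical predicate over the two request headers.
function requestAllowed(
  host: string | null,
  origin: string,
  allowedHosts: string[],
): boolean {
  if (!host) return false;
  try {
    // ALLOWED_HOSTS is set to the public hostname.
    const hostname = new URL(`http://${host}`).hostname;
    if (!LOOPBACK.includes(hostname) && !allowedHosts.includes(hostname)) {
      return false;
    }
    // Parse Host under Origin's scheme so default ports compare equal.
    const originUrl = new URL(origin);
    return originUrl.host === new URL(`${originUrl.protocol}//${host}`).host;
  } catch {
    return false; // unparseable header, including the literal Origin "null"
  }
}
```

The `Host` check blocks a rebound DNS name from reaching the routes, and the
`Origin` check blocks a cross-site page from calling them.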
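
A minimal sketch of one list serving both the picker and the server check.
`MODELS`, its placeholder entries, `pickerOptions`, and `parseModelOverride`
are hypothetical; the real list lives in `src/lib/models.ts`.

```typescript
// ASSUMPTION: placeholder ids, not real model names.
const MODELS = ["model-a", "model-b"] as const;
type ModelId = (typeof MODELS)[number];

// Client side: the picker renders straight from the shared list.
const pickerOptions: readonly ModelId[] = MODELS;

// Server side: reject any override that is not on the same list.
function parseModelOverride(input: unknown): ModelId | undefined {
  if (input === undefined) return undefined; // no override requested
  if (typeof input === "string" && (MODELS as readonly string[]).includes(input)) {
    return input as ModelId;
  }
  throw new Error("model is not in the allowed list");
}
```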
