# Road trip planner: stream sessions, scope vault credentials, override models, and review plans agent-to-agent

A Next.js chat built directly on a [Claude Managed Agent](https://platform.claude.com/docs/en/managed-agents/overview) [session](https://platform.claude.com/docs/en/managed-agents/sessions). There is no chat framework and no database: the session's event log is the message list, the live tokens are its SSE tail, and the only server code in the streaming path is a thin proxy that keeps the API key out of the browser. The agent plans road trips around any US national park. You'll see four API features on one screen:

1. **Stream the turn live.** `event_deltas[]=...` on [`GET /v1/sessions/{id}/events/stream`](https://platform.claude.com/docs/en/managed-agents/events-and-streaming) interleaves previews with the buffered event log. `agent.message` previews carry the reply token by token, and `agent.thinking` previews fire the moment extended thinking starts. Tool calls, results, retries, and usage ride the same stream, so the UI renders the whole turn as it happens. Without previews, the same chat sits blank for seconds and then shows a whole paragraph at once.
2. **Inject [vault credentials](https://platform.claude.com/docs/en/managed-agents/vaults) at a specific request location.** The agent authenticates to two vendor APIs with keys it never holds. The National Park Service wants its key in a request header and Windy wants it inside the JSON body. The `injection_location` field on each credential controls where the placeholder may be swapped for the real value at egress.
3. **Override agent settings per session.** Every session is created with the `agent_with_overrides` selector. The model picker adds a `model` override to it, rerunning the same stored agent on a different model. One agent, no per-user copies, no new versions.
4. **Hand the draft to a second agent.** The planner is a `multiagent` coordinator with one roster entry: a reviewer agent running Opus. When the planner drafts an itinerary, it spawns the reviewer as a session thread, messages it the draft, and waits for the critique. The whole exchange is ordinary session events (`session.thread_created`, `agent.thread_message_sent`, `agent.thread_message_received`) on the same stream the chat already renders, so you watch the two agents talk to each other.

```
browser ──▶ POST /api/chat ──▶ sessions.events.send(user.message)
   ▲
   │ one EventSource              GET /v1/sessions/{id}/events/stream
   └── GET /api/stream ◀──────────   ?event_deltas[]=agent.message
       (a thin SSE proxy)            &event_deltas[]=agent.thinking

   src/lib/use-managed-agent-session.ts: accumulate previews (SDK helper),
   append buffered events, fold the log into turns, render

sandbox ── curl -H "X-Api-Key: $NATIONAL_PARK_SERVICE_API_KEY" ──▶ egress ──▶ developer.nps.gov
           the env var is an opaque placeholder                    └─ swaps in the real key when the
                                                                      host and the location are allowed

planner ── agent.thread_message_sent (the draft) ──▶ reviewer thread (Opus, same session)
        ◀── agent.thread_message_received (the critique) ──┘
```
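
The upstream URL in the first diagram repeats `event_deltas[]` once per preview type. A minimal sketch of building it, assuming the API origin is `https://api.anthropic.com`. The `streamUrl` helper is hypothetical and is not the code in the SSE proxy:

```ts
// Assumption: the API origin. The diagram only names the path.
const API_BASE = "https://api.anthropic.com";

// The two preview types the diagram asks for.
const PREVIEW_TYPES = ["agent.message", "agent.thinking"];

// Hypothetical helper: the URL a proxy would open for one session's tail.
function streamUrl(sessionId: string, previews: string[] = PREVIEW_TYPES): string {
  // Encode the ID so a "/" inside it cannot add path segments.
  const path = `/v1/sessions/${encodeURIComponent(sessionId)}/events/stream`;
  const url = new URL(path, API_BASE);
  // append(), not set(): the key repeats once per preview type.
  for (const type of previews) url.searchParams.append("event_deltas[]", type);
  return url.toString();
}
```

`URLSearchParams` percent-encodes the brackets, so the query reads `event_deltas%5B%5D=agent.message&event_deltas%5B%5D=agent.thinking` on the wire. An empty `previews` list gives the plain buffered stream.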

The session is the backend: the agent remembers the conversation, the transcript is `GET /v1/sessions/{id}/events`, and the browser holds one httpOnly cookie with the session id.

The new API calls, and where to read them:

- `event_deltas` on the session event stream: [`src/app/api/stream/route.ts`](./src/app/api/stream/route.ts), the SSE proxy
- the SDK's `accumulateManagedAgentsEvent` folding previews in the browser: [`src/lib/use-managed-agent-session.ts`](./src/lib/use-managed-agent-session.ts)
- the event log folded into renderable turns: [`src/lib/transcript.ts`](./src/lib/transcript.ts)
- `injection_location` provisioned on each credential: the two credential blocks in [`agents/setup.sh`](./agents/setup.sh)
- `injection_location` flipped on a live credential: one `ant` CLI call, step 2 below
- `agent_with_overrides` on session create: [`src/app/api/session/route.ts`](./src/app/api/session/route.ts)
- the `multiagent` coordinator roster on the planner agent: [`agents/roadtrip-planner.md`](./agents/roadtrip-planner.md)
- thread events folded into the rail and the chat: [`src/lib/transcript.ts`](./src/lib/transcript.ts)

## Quickstart

Needs Node 20 or later, the [`ant` CLI](https://platform.claude.com/docs/en/cli-sdks-libraries/cli/quickstart) 2.0 or later (`brew install anthropics/tap/ant`), `jq`, and Anthropic auth for an organization with Managed Agents access: `ant auth login` once, or an API key from [platform.claude.com](https://platform.claude.com/). It also needs two free vendor keys:

- A National Park Service API key, emailed instantly: <https://www.nps.gov/subjects/developer/get-started.htm>
- A Windy Point Forecast API key, free tier: <https://api.windy.com/point-forecast/docs>

```bash
cd managed-agents/roadtrip-planner
npm install
claude "walk me through setting this up"   # reads skill.md and drives the rest
```

Or by hand:

```bash
ant auth login            # or put ANTHROPIC_API_KEY in .env
cp .env.example .env      # fill in NATIONAL_PARK_SERVICE_API_KEY and WINDY_API_KEY
./agents/setup.sh         # `ant apply`: environment + vault + 2 agents; then the 2 credentials
npm run dev               # http://localhost:3000
```

`setup.sh` runs [`ant apply`](https://platform.claude.com/docs/en/cli-sdks-libraries/cli/apply) on four files: the planner in [`agents/roadtrip-planner.md`](./agents/roadtrip-planner.md) and the reviewer in [`agents/plan-reviewer.md`](./agents/plan-reviewer.md) (frontmatter is the configuration, prose is the system prompt), the environment in [`environments/roadtrip-planner.yaml`](./environments/roadtrip-planner.yaml), and the vault in [`vaults/roadtrip-planner.yaml`](./vaults/roadtrip-planner.yaml). The planner's roster names the reviewer's file, so `ant apply` creates the reviewer first and pins the planner to the reviewer's version. `ant apply` records every ID in `claude-lock.json`, which the app reads. It never touches a secret, so `setup.sh` then puts the two vendor keys into the vault as credentials.

To change either agent (model, prompt, tools), edit its file and re-run `./agents/setup.sh`: `ant apply` publishes a new version that new trips pick up. `./agents/teardown.sh` archives everything and removes `claude-lock.json`. This repository keeps that file out of version control, since every reader creates their own resources. In a project of your own, commit it.
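
Reading the vault's ID back out of `claude-lock.json` could look like the sketch below. The `resources[path].id` shape and the key come from the `jq` filter in step 2. Both helpers are hypothetical rather than the contents of `src/lib/resources.ts`:

```ts
// Only the part of the lock file this sketch needs; other fields are ignored.
interface LockFile {
  resources: Record<string, { id: string } | undefined>;
}

// Hypothetical helper: fail with a hint when setup has not created the resource.
function resourceId(lock: LockFile, path: string): string {
  const entry = lock.resources[path];
  if (!entry) {
    throw new Error(`${path} is not in claude-lock.json; run ./agents/setup.sh`);
  }
  return entry.id;
}

// Hypothetical helper: takes the file's contents, not its path.
function readIds(lockJson: string) {
  const lock = JSON.parse(lockJson) as LockFile;
  return {
    vaultId: resourceId(lock, "./vaults/roadtrip-planner.yaml"),
  };
}
```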

Setup provisions each credential with the injection location its vendor documents, hardcoded in [`agents/setup.sh`](./agents/setup.sh):

| secret | host | injected in |
|---|---|---|
| `NATIONAL_PARK_SERVICE_API_KEY` | `developer.nps.gov` | header (`X-Api-Key`) |
| `WINDY_API_KEY` | `api.windy.com` | body (`"key": ...`) |

Same credential type, same vault, opposite `injection_location`. The model never sees either value.
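
The swap itself happens on the platform, outside this repository. As a mental model only, the rule can be sketched as plain string substitution gated on host and location. Every type, function, placeholder, and key below is hypothetical:

```ts
// Hypothetical model of a vault credential.
interface VaultSecret {
  placeholder: string; // what the sandbox env var holds
  value: string; // the real key, never visible in the sandbox
  allowedHosts: string[];
  injectionLocation: { header: boolean; body: boolean };
}

interface OutboundRequest {
  host: string;
  headers: Record<string, string>;
  body: string;
}

// Hypothetical model of egress: swap only on an allowed host, in an allowed location.
function applyEgress(req: OutboundRequest, secret: VaultSecret): OutboundRequest {
  if (!secret.allowedHosts.includes(req.host)) return req;
  const swap = (text: string) => text.split(secret.placeholder).join(secret.value);
  const headers: Record<string, string> = {};
  for (const [key, value] of Object.entries(req.headers)) {
    headers[key] = secret.injectionLocation.header ? swap(value) : value;
  }
  const body = secret.injectionLocation.body ? swap(req.body) : req.body;
  return { host: req.host, headers, body };
}

// Made-up values standing in for the NPS row of the table.
const npsSecret: VaultSecret = {
  placeholder: "PLACEHOLDER_NPS",
  value: "real-nps-key",
  allowedHosts: ["developer.nps.gov"],
  injectionLocation: { header: true, body: false },
};

const npsCall: OutboundRequest = {
  host: "developer.nps.gov",
  headers: { "X-Api-Key": "PLACEHOLDER_NPS" },
  body: "",
};
```

In this model `applyEgress(npsCall, npsSecret)` sends the real key in `X-Api-Key`. The same placeholder in the body, or in a header bound for another host, goes out unchanged.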

## Before you deploy

This demo has no user accounts. The cookie ties one browser to one session and nothing more, so run it on localhost. Three safeguards are in place, and all three need to stay if you fork it:

- **Every route checks that the session belongs to this app.** The cookie value comes from the browser and becomes an API path parameter, and the server's Anthropic credentials can see every session in the workspace. `ownedSession()` in [`src/lib/client.ts`](./src/lib/client.ts) only accepts an ID that resolves, was created on this quickstart's planner agent, and is still live. Stream, chat, and interrupt answer 403 to anything else, and `/api/session` starts a new trip instead of returning someone else's events. Keep that function in the path of anything that takes a session ID from a client.
- **Every `/api/*` request has to come from this app's own page.** A web page open in the same browser can POST to `localhost:3000` with no preflight, and a DNS rebinding page can make itself same-origin with it. Either one could create sessions on your Anthropic credentials. [`src/proxy.ts`](./src/proxy.ts) refuses a request whose `Host` is not loopback or listed in `ALLOWED_HOSTS`, whose `Origin` does not match `Host`, or that the browser marks `Sec-Fetch-Site: cross-site`. Set `ALLOWED_HOSTS` to the public hostname if you serve the app from one.
- **The `model` override is checked against the picker's list** ([`src/lib/models.ts`](./src/lib/models.ts)) before it reaches `sessions.create`, so a caller cannot run your agent on a model you did not offer.
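
The first two checks reduce to small predicates. A sketch, not the code in `src/proxy.ts` or `src/lib/client.ts`: the function names and the `SessionInfo` fields are hypothetical, and so are the exact loopback list and the choice to allow a request with no `Origin` header:

```ts
interface GateHeaders {
  host: string;
  origin?: string;
  secFetchSite?: string;
}

// Assumption: the hostnames treated as loopback.
const LOOPBACK = ["localhost", "127.0.0.1", "[::1]"];

// Hypothetical version of the same-page gate.
function isAllowedRequest(h: GateHeaders, allowedHosts: string[]): boolean {
  const host = h.host.toLowerCase();
  const hostname = host.replace(/:\d+$/, ""); // drop the port
  // A DNS rebinding page is same-origin, but its Host is still the attacker's name.
  if (!LOOPBACK.includes(hostname) && !allowedHosts.includes(hostname)) return false;
  if (h.secFetchSite === "cross-site") return false;
  // Assumption: no Origin header (as on a same-origin GET) is acceptable.
  if (h.origin === undefined) return true;
  try {
    return new URL(h.origin).host === host;
  } catch {
    return false; // unparseable, for example the literal "null"
  }
}

// Hypothetical, flattened view of a retrieved session.
interface SessionInfo {
  agentId: string;
  live: boolean;
}

// Resolves, was created on this app's planner, and is still live.
function isOwnedSession(session: SessionInfo | undefined, plannerId: string): boolean {
  return session !== undefined && session.agentId === plannerId && session.live;
}
```

The `Host` check and the `Origin` check stop different attacks. A rebinding page passes the `Origin` comparison and fails on `Host`, while an ordinary cross-site POST to `localhost:3000` passes on `Host` and fails on `Origin`.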

Put real authentication in front of all four routes before exposing the app beyond your machine.

## Four things to do with it

Each one is a runnable step. Together they are the quickstart.

### 1. Ask for a trip

"Plan a 5 day road trip split between Zion and Bryce Canyon for the first week of October." The agent resolves the parks first (`/parks?q=...`), then plans from what the APIs return. The status line flips to "thinking..." the moment the model starts reasoning. That is the `agent.thinking` preview: the buffered event only lands when thinking ends. The reply renders as the model writes it. The right rail shows each `curl` the agent runs in its sandbox (it budgets itself to five per question), each against an allowed host, each authenticated with a key it cannot read. Any park works: swap in Acadia, Yellowstone, or Joshua Tree.

### 2. Flip one field and watch a vendor reject the placeholder

Update the live credential with the `ant` CLI. It uses the same credentials `./agents/setup.sh` did. The vault's ID is in `claude-lock.json`, and the vault lists its credentials:

```bash
vault=$(jq -r '.resources["./vaults/roadtrip-planner.yaml"].id' claude-lock.json)
nps=$(ant beta:vaults:credentials list --vault-id "$vault" --format jsonl | jq -r 'select(.auth.secret_name == "NATIONAL_PARK_SERVICE_API_KEY").id')
ant beta:vaults:credentials update \
  --vault-id "$vault" \
  --credential-id "$nps" \
  --auth '{type: environment_variable, injection_location: {header: false, body: true}}'
```

The National Park Service only accepts its key in a header, and header injection is now off for that credential. Nothing substitutes the placeholder, the next NPS call carries it literally, and NPS rejects it. Ask "is anything closed at the park right now" and watch the 4xx land in the tool rail: the agent shows the status and body, retries the documented header location once, then says plainly that NPS is rejecting its key while it keeps planning with the weather API. Heal it by setting the credential back to the location its vendor documents:

```bash
ant beta:vaults:credentials update \
  --vault-id "$vault" \
  --credential-id "$nps" \
  --auth '{type: environment_variable, injection_location: {header: true, body: false}}'
```

One field, no secret rotation, no redeploy, visible consequence. The same flip works the other way on the Windy credential (`secret_name == "WINDY_API_KEY"`, with the two booleans inverted), because Windy only documents body auth.
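
If the inversion is hard to keep straight, the four possible `--auth` values follow from each vendor's documented location. A small sketch with a hypothetical `authArg` helper; the string format is copied from the two commands above:

```ts
type SecretName = "NATIONAL_PARK_SERVICE_API_KEY" | "WINDY_API_KEY";

// Where each vendor documents its key.
const DOCUMENTED: Record<SecretName, "header" | "body"> = {
  NATIONAL_PARK_SERVICE_API_KEY: "header",
  WINDY_API_KEY: "body",
};

// Hypothetical helper: "heal" enables the documented location, "break" the other one.
function authArg(secret: SecretName, mode: "break" | "heal"): string {
  const header = (DOCUMENTED[secret] === "header") === (mode === "heal");
  return `{type: environment_variable, injection_location: {header: ${header}, body: ${!header}}}`;
}

console.log(authArg("WINDY_API_KEY", "break"));
// {type: environment_variable, injection_location: {header: true, body: false}}
```

Breaking Windy uses the same value that heals NPS, and the reverse.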

### 3. Run the same agent on a different model

Pick another model in the header. A new trip starts with a `model` override on the selector every session already uses:

```ts
client.beta.sessions.create({
  agent: { type: "agent_with_overrides", id: agentId, model: "claude-opus-5" },
  // ...
});
```

The override replaces the stored agent's model for this session only. The header shows the model from the session's resolved `agent` snapshot (`session.agent.model`), so what you read is what the API resolved, not what the client asked for. The stored agent never changes: no copy, no new version, and "New trip" returns to its configured model. `system`, `tools`, `mcp_servers`, and `skills` are overridable the same way.
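
Because every session uses the same selector, the override is just an optional field added after validation. A minimal sketch, with the two models this README names as a sample list (the real list is in `src/lib/models.ts`); `agentSelector` is a hypothetical helper:

```ts
// Sample list.
const OFFERED_MODELS = ["claude-sonnet-5", "claude-opus-5"];

interface AgentSelector {
  type: "agent_with_overrides";
  id: string;
  model?: string;
}

// Hypothetical helper: builds the `agent` argument for sessions.create.
function agentSelector(agentId: string, requestedModel?: string): AgentSelector {
  const selector: AgentSelector = { type: "agent_with_overrides", id: agentId };
  // No override: the session runs the stored agent's configured model.
  if (requestedModel === undefined) return selector;
  if (!OFFERED_MODELS.includes(requestedModel)) {
    throw new Error(`model not offered: ${requestedModel}`);
  }
  return { ...selector, model: requestedModel };
}
```

Leaving `model` off entirely, rather than sending a default, lets an edit to the planner's file change the model for new trips without touching the app.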

### 4. Watch the planner get its plan reviewed

Ask for a full multi-day itinerary (step 1's Zion and Bryce prompt works). After the draft is written, the status line flips to "waiting on Plan reviewer...": the planner spawned its roster agent as a session thread and messaged it the draft. The reviewer is a second stored agent. The planner's roster names its file, and `ant apply` turns that path into the reviewer's ID and version, creating the reviewer first:

```markdown
# agents/plan-reviewer.md
---
name: Plan reviewer
model: claude-opus-5
tools:
  - type: agent_toolset_20260401
    default_config:
      enabled: false
---
You review road trip itineraries drafted by another agent. ...

# agents/roadtrip-planner.md
---
name: Road trip planner
model: claude-sonnet-5
multiagent:
  type: coordinator
  agents:
    - ./plan-reviewer.md    # ant apply sends {type: agent, id, version}
---
```
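
The path-to-reference step can be pictured as a two-pass ordering, which is enough because rosters are flat (at most 20 entries, depth limit 1). This is an illustration of the described behavior, not how `ant` is implemented. All names are hypothetical, and roster entries are resolved relative to the coordinator's file, as with `./plan-reviewer.md` above:

```ts
import { dirname, join } from "node:path";

interface AgentFile {
  path: string; // e.g. "agents/plan-reviewer.md"
  roster: string[]; // paths of other agent files, relative to this one; empty for a plain agent
}

interface AgentRef {
  type: "agent";
  id: string;
  version: number;
}

// Hypothetical stand-in for the call that creates one agent.
type CreateAgent = (path: string, roster: AgentRef[]) => AgentRef;

function applyAgents(files: AgentFile[], create: CreateAgent): Map<string, AgentRef> {
  // Pass 1: agents without a roster, so their refs exist before anyone needs them.
  const leaves = new Map<string, AgentRef>();
  for (const file of files.filter((f) => f.roster.length === 0)) {
    leaves.set(file.path, create(file.path, []));
  }
  // Pass 2: coordinators, with each path replaced by a pinned ref.
  const created = new Map(leaves);
  for (const file of files.filter((f) => f.roster.length > 0)) {
    if (file.roster.length > 20) throw new Error(`${file.path}: roster too large`);
    const refs = file.roster.map((path) => {
      const ref = leaves.get(join(dirname(file.path), path));
      // Missing here means an unknown file or one with its own roster.
      if (!ref) throw new Error(`${file.path}: cannot use ${path} in a roster`);
      return ref;
    });
    created.set(file.path, create(file.path, refs));
  }
  return created;
}
```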

Nobody asks for the review. The roster grants the capability, and the planner's own system prompt decides when to use it: a new day-by-day itinerary gets reviewed, a quick factual answer does not. The send is not a tool call and not an app request. The only trace is the thread events themselves.

Two models in one session: the planner drafts on Sonnet, the gut-check runs on Opus. The reviewer's toolset is deny-by-default, which is both a security boundary (a poisoned draft has no tool to reach) and what keeps the review fast: it judges the draft text alone. Its reply still routes back, because agent-to-agent messaging is platform machinery, not a tool.

The exchange renders in two places, fed by the same events. In the chat, two chips: "to Plan reviewer" (the draft going out) and "from Plan reviewer" (the critique coming back). In the rail: `session.thread_created`, then both `agent.thread_message_*` events with their full text, then the thread's status events as it goes idle. The planner's final reply ends with a "Reviewer flagged" line when the critique raised something it could not verify from the APIs.
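
One pass over the log can feed both views. A sketch under two assumptions: the `text` and `agentName` fields are hypothetical simplifications of the real event payloads, and thread status events are assumed to share the `session.thread_` prefix. The real fold is in `src/lib/transcript.ts`:

```ts
// Hypothetical, flattened event shape.
interface LogEvent {
  type: string;
  text?: string;
  agentName?: string;
}

interface Chip {
  label: string;
  text: string;
}

// Direction word for each agent-to-agent message type.
const DIRECTION: Record<string, string | undefined> = {
  "agent.thread_message_sent": "to",
  "agent.thread_message_received": "from",
};

function foldThreadEvents(events: LogEvent[]): { chips: Chip[]; rail: string[] } {
  const chips: Chip[] = [];
  const rail: string[] = [];
  for (const e of events) {
    const direction = DIRECTION[e.type];
    if (direction) {
      // Messages appear in both places, with their full text in the rail.
      const text = e.text ?? "";
      chips.push({ label: `${direction} ${e.agentName ?? "agent"}`, text });
      rail.push(`${e.type}: ${text}`);
    } else if (e.type.startsWith("session.thread_")) {
      // Assumption: creation and status events share this prefix. Rail only.
      rail.push(e.type);
    }
  }
  return { chips, rail };
}
```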

The review costs one extra agent and zero plumbing: no queue, no webhook, no second session. The thread lives inside the session, its lifecycle events cross-post to the stream the page already holds open, and the agent-to-agent messages are persisted events, so the exchange survives a reload like everything else.

## The client

A Managed Agents session already is a resumable chat backend, so the client is three pieces, all in [`src/lib/use-managed-agent-session.ts`](./src/lib/use-managed-agent-session.ts) and [`src/lib/transcript.ts`](./src/lib/transcript.ts):

- **One EventSource** on `/api/stream`, a thin proxy of the session's SSE tail. The browser owns reconnect, and every connect re-fetches the event log first: the stream is a tail, not a replay, and previews are never persisted. That re-fetch is the whole resume story: reload mid-answer and the page rebuilds from the log, then shows the in-flight reply when its buffered event lands.
- **The SDK's `accumulateManagedAgentsEvent`**, run in the browser, folds `event_start` / `event_delta` previews into one growing `agent.message` snapshot. Previews are speculative: the buffered event with the same id retires the snapshot, and because the ids match, the rendered part does not jump. A delta for a preview the client never saw open (it attached mid-generation) is dropped, and the buffered event delivers the whole thing. An errored model request never produces its buffered event, so its terminal `span.model_request_end` drops the snapshot instead.
- **One fold** from the event array to renderable turns. The same fold runs over hydrated history and the live array, so a reload renders what streaming rendered, turn stats included.
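
The preview rules above can be sketched as a reducer. This is a hand-written stand-in for illustration, not `accumulateManagedAgentsEvent` or its signature. The item shapes are hypothetical, and de-duplication by id is a design choice made here:

```ts
// Hypothetical, simplified shapes.
interface LogEntry {
  id: string;
  type: string;
  text?: string;
}

type StreamItem =
  | { kind: "event_start"; id: string }
  | { kind: "event_delta"; id: string; text: string }
  | { kind: "buffered"; entry: LogEntry };

interface ClientState {
  log: LogEntry[];
  preview: { id: string; text: string } | null;
}

// On every connect: start from the fetched log. Previews are never persisted.
function hydrate(log: LogEntry[]): ClientState {
  return { log: [...log], preview: null };
}

function step(state: ClientState, item: StreamItem): ClientState {
  const preview = state.preview;
  switch (item.kind) {
    case "event_start":
      return { ...state, preview: { id: item.id, text: "" } };
    case "event_delta":
      // Never saw this preview open: drop the delta, wait for the buffered event.
      if (!preview || preview.id !== item.id) return state;
      return { ...state, preview: { id: preview.id, text: preview.text + item.text } };
    case "buffered": {
      const entry = item.entry;
      const retired = preview !== null && preview.id === entry.id;
      // Drops a preview whose buffered event never came (its model request errored).
      const ended = entry.type === "span.model_request_end";
      // Skip ids that are already in the log.
      const seen = state.log.some((e) => e.id === entry.id);
      return {
        log: seen ? state.log : [...state.log, entry],
        preview: retired || ended ? null : preview,
      };
    }
  }
}
```

Using the event id as the render key for both the preview and the buffered entry is what keeps the reply in place when one replaces the other.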

Everything else on the stream is a status signal: `agent.thinking` previews drive the activity line, `span.model_request_*` events drive the working state and token stats, `agent.thread_message_sent` flips the activity line to "waiting on Plan reviewer..." until the reply lands, and `session.error` distinguishes a retry in progress from a dead turn. Stop is a real API verb: the button POSTs `user.interrupt`, the agent winds down, and the `session.status_idle` that follows flips the UI back to ready.
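
Those signals fit a small state machine. A sketch only: the `preview` and `retrying` flags are this sketch's own rather than event fields, and keeping "failed" on screen after idle is a design choice made here:

```ts
type Activity =
  | "ready"
  | "working"
  | "thinking..."
  | "waiting on Plan reviewer..."
  | "retrying"
  | "failed";

// Hypothetical, flattened signal shape.
interface Signal {
  type: string;
  preview?: boolean; // true for a preview, false or absent for a buffered event
  retrying?: boolean; // true when session.error reports a retry in progress
}

function nextActivity(current: Activity, signal: Signal): Activity {
  switch (signal.type) {
    case "session.error":
      return signal.retrying ? "retrying" : "failed";
    case "session.status_idle":
      return current === "failed" ? "failed" : "ready";
    case "agent.thread_message_sent":
      return "waiting on Plan reviewer...";
    case "agent.thread_message_received":
      return "working";
  }
  // Hold the waiting line until one of the cases above replaces it.
  if (current === "waiting on Plan reviewer...") return current;
  if (signal.type === "agent.thinking") {
    // The preview marks the start of thinking, the buffered event marks the end.
    return signal.preview ? "thinking..." : "working";
  }
  if (signal.type === "span.model_request_start") return "working";
  return current;
}
```

Note that `user.interrupt` has no case. The UI does not guess that the stop worked; it waits for `session.status_idle`.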

<details>
<summary><strong>Caveats</strong></summary>

- `injection_location` has two flags: `header` and `body`. There is no query-string option, so a key in `?api_key=...` is never substituted. APIs that only accept query-param auth can't use environment variable credentials, and if the agent falls back to NPS's `?api_key=` form the request carries the placeholder.
- Two allowlists must agree. The [environment](https://platform.claude.com/docs/en/managed-agents/environments)'s `networking.allowed_hosts` controls what the sandbox can reach at all, and the credential's `networking.allowed_hosts` controls where its secret may be substituted. A host missing from the first never connects, and a host missing from the second gets the placeholder. Both list exact hosts. A wildcard on the credential would let the real key be substituted on a host you did not mean.
- Streaming previews cover `agent.message` (text deltas) and `agent.thinking` (start only) on the session's primary thread. Tool calls and subagent threads arrive as buffered events, so the reviewer's critique lands whole, not token by token.
- The roster is flat: 1 to 20 entries, and a roster agent cannot have a roster of its own (depth limit 1). The model picker overrides the planner only. The reviewer thread always runs the reviewer agent's stored model.
- Vaults and the model both attach at `sessions.create`. You can update a credential in a vault a running session already holds, but a different vault or a different model means a new session, which is why the picker starts a new trip.
- `./agents/setup.sh` creates the two credentials once. Re-running it applies edits to the vault, environment, and both agents from their files, but leaves live credentials alone so a flip from step 2 survives. To rotate a vendor key, update the credential's `secret_value` with `ant beta:vaults:credentials update`, or run `./agents/teardown.sh` and set up again.
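
The two-allowlist caveat is easy to check mechanically before adding a vendor. A sketch of such a check; `lintAllowlists` is hypothetical, takes the host lists as plain arrays, and assumes exact-match hosts:

```ts
// Hypothetical helper: compares the environment's list with each credential's list.
function lintAllowlists(
  environmentHosts: string[],
  credentialHosts: Record<string, string[]>,
): string[] {
  const findings: string[] = [];
  const covered = new Set<string>();
  for (const [secret, hosts] of Object.entries(credentialHosts)) {
    for (const host of hosts) {
      covered.add(host);
      if (host.includes("*")) {
        findings.push(`${secret}: wildcard ${host} may expose the real key`);
      } else if (!environmentHosts.includes(host)) {
        findings.push(`${secret}: ${host} never connects (not in the environment)`);
      }
    }
  }
  for (const host of environmentHosts) {
    // Harmless for a host that needs no key, a 4xx for one that does.
    if (!covered.has(host)) findings.push(`${host}: reachable, but gets placeholders only`);
  }
  return findings;
}
```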

</details>

## Files

| file | what it does |
|---|---|
| `agents/roadtrip-planner.md`, `agents/plan-reviewer.md` | The planner (with its roster) and the reviewer, as files for `ant apply` |
| `environments/roadtrip-planner.yaml`, `vaults/roadtrip-planner.yaml` | The sandbox and the vault container, as files for `ant apply` |
| `agents/setup.sh` | `ant apply` for the four resources, then the two credentials. Creates on the first run, updates in place after |
| `agents/teardown.sh` | Archive sessions and everything in `claude-lock.json`, then remove it |
| `src/lib/resources.ts` | Reads the planner, environment, and vault IDs from `claude-lock.json` |
| `src/lib/client.ts` | The shared SDK client, the session cookie name, and `ownedSession()` |
| `src/lib/models.ts` | The models the picker offers and `/api/session` accepts |
| `src/lib/use-managed-agent-session.ts` | The client runtime: one EventSource, the SDK accumulator, send/stop |
| `src/lib/transcript.ts` | The event log folded into renderable turns |
| `src/proxy.ts` | The gate on every `/api/*` route: loopback or `ALLOWED_HOSTS`, and same-origin only |
| `src/app/api/session/route.ts` | Create or resume the session behind the cookie, return the event log |
| `src/app/api/stream/route.ts` | SSE proxy of the session tail (the API key stays server-side) |
| `src/app/api/chat/route.ts` | Send one `user.message` |
| `src/app/api/interrupt/route.ts` | Send `user.interrupt` (the stop button) |
| `src/app/page.tsx` | The chat, the model picker, the tool rail |
| `skill.md` | Setup walkthrough and debugging table |

Requires `@anthropic-ai/sdk` ≥ 1.0.0.
