# Setup walkthrough

Work top to bottom. Every step has a verification before the next one starts.

## 1. Keys

| key | where | notes |
|---|---|---|
| Anthropic auth | `ant auth login`, or an API key from <https://platform.claude.com/> | the CLI and the app share the login. With a key, uncomment `ANTHROPIC_API_KEY` in `.env`. The org needs Managed Agents access |
| `NATIONAL_PARK_SERVICE_API_KEY` | <https://www.nps.gov/subjects/developer/get-started.htm> | free, emailed instantly |
| `WINDY_API_KEY` | <https://api.windy.com/point-forecast/docs> | free tier, point-forecast product |

```bash
cp .env.example .env   # then fill in the two vendor keys
```

Verify the vendor keys from your own machine before involving the sandbox:

```bash
# export every variable in .env into this shell
set -a; . ./.env; set +a
# NPS takes the key in a header
curl -sS "https://developer.nps.gov/api/v1/alerts?parkCode=acad&limit=1" -H "X-Api-Key: $NATIONAL_PARK_SERVICE_API_KEY" | head -c 300; echo
# Windy takes the key in the JSON body
curl -sS -X POST "https://api.windy.com/api/point-forecast/v2" \
  -H "Content-Type: application/json" \
  -d '{"lat":44.35,"lon":-68.21,"model":"gfs","parameters":["temp"],"levels":["surface"],"key":"'"$WINDY_API_KEY"'"}' | head -c 300; echo
```

Both should return JSON data. A 403 here is a key problem, not a quickstart problem.
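
An error body may be JSON as well, so the status code is the safer thing to read. A minimal sketch that repeats the NPS request and keeps only the status. `verdict` and `check_nps` are hypothetical helpers, not part of the quickstart.

```bash
# Hypothetical helper: turn a vendor name and an HTTP status into a one-line verdict.
verdict() {
  case "$2" in
    2??)     echo "$1: ok ($2)" ;;
    403)     echo "$1: key rejected ($2)" ;;
    000)     echo "$1: no HTTP response" ;;    # curl reports 000 when nothing came back
    *)       echo "$1: unexpected status $2" ;;
  esac
}

# Hypothetical helper: send the NPS request, discard the body, keep the status code.
check_nps() {
  code=$(curl -sS -o /dev/null -w '%{http_code}' \
    -H "X-Api-Key: $NATIONAL_PARK_SERVICE_API_KEY" \
    "https://developer.nps.gov/api/v1/alerts?parkCode=acad&limit=1")
  verdict nps "$code"
}
```

Run `check_nps` in the shell where you loaded `.env`. The same `-o /dev/null -w '%{http_code}'` flags work on the Windy request.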

## 2. Provision

```bash
npm install
./agents/setup.sh
```

Setup needs `ant` 2.0 or later and `jq`. It runs `ant apply` with `--yes`, which creates four resources and records their IDs in `claude-lock.json`:

- the environment (networking limited to `developer.nps.gov` and `api.windy.com`)
- the vault
- the reviewer agent (Opus, review-only prompt)
- the planner agent (bash on, `web_search`/`web_fetch` off, a `multiagent` coordinator roster naming the reviewer's file)

Setup then adds two `environment_variable` credentials to the vault, each with `injection_location` hardcoded to the place its vendor documents (NPS: header, Windy: body).
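
The presence of the two tools can be checked before anything is created. A minimal sketch; it does not check the `ant` version. `preflight` is a hypothetical name.

```bash
# Hypothetical helper: confirm both tools are on PATH.
preflight() {
  for tool in ant jq; do
    command -v "$tool" >/dev/null 2>&1 || { echo "missing: $tool"; return 1; }
  done
  echo "preflight ok"
}
```

Use it as `preflight && ./agents/setup.sh`. Apache Ant also installs a binary named `ant`, so finding the name on `PATH` is not proof that it is the right tool.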

`ant apply` records each resource in the lockfile as soon as it exists, so re-running after a partial failure picks up where the last run stopped. Re-running after a full run applies any edits in the vault, environment, and agent files. An agent update creates a new version that new trips pick up, and a reviewer update also re-pins the planner's roster. The two credentials are created once and then left alone, so the credential flip from README step 2 survives a re-run.
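
The two re-run behaviors (reconcile for lockfile resources, create-once for credentials) can be modeled without touching the API. This is a toy model, not the real `setup.sh`: the plain-text state files, `apply_resource`, `create_once`, and the names `nps` and `windy` are all hypothetical.

```bash
lock=$(mktemp)    # hypothetical stand-in for claude-lock.json: one name per line
creds=$(mktemp)   # hypothetical stand-in for the credentials already in the vault

# Create and record a new resource, or reconcile one that is already recorded.
apply_resource() {
  if grep -qx "$1" "$lock"; then
    echo "reconcile $1"
  else
    echo "$1" >> "$lock"
    echo "create $1"
  fi
}

# Create a credential the first time, then never touch it again.
create_once() {
  if grep -qx "$1" "$creds"; then
    echo "keep $1"
  else
    echo "$1" >> "$creds"
    echo "create $1"
  fi
}

# First run fails after two resources.
for r in environment vault; do apply_resource "$r"; done
# Second run reconciles those two and creates the rest.
for r in environment vault reviewer planner; do apply_resource "$r"; done
for c in nps windy; do create_once "$c"; done
# Any later run leaves the credentials alone.
create_once windy   # prints: keep windy
```

Writing the record right after each create, rather than once at the end, is what lets a run that fails partway pick up where it stopped.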

Verify: `claude-lock.json` lists four resources, and `ant beta:agents retrieve --agent-id "$(jq -r '.resources["./agents/roadtrip-planner.md"].id' claude-lock.json)" --transform multiagent` shows the reviewer's ID and version in the roster.
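
The lockfile half of that check can be scripted. A minimal sketch, assuming every entry under `.resources` has an `id` field the way the planner's entry does. `check_lock` is a hypothetical helper.

```bash
# Hypothetical helper: list each resource with its ID, then require exactly four.
check_lock() {
  file=${1:-claude-lock.json}
  # Assumption: every entry under .resources carries an id.
  jq -r '.resources | to_entries[] | "\(.key) \(.value.id)"' "$file" || return 1
  count=$(jq '.resources | length' "$file")
  [ "$count" -eq 4 ] || { echo "expected 4 resources, found $count" >&2; return 1; }
}
```

Run `check_lock` beside `package.json`. Fewer than four entries suggests `ant apply` stopped partway.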

## 3. Run

```bash
npm run dev
```

Open <http://localhost:3000>. The page creates one session per browser on load (cookie `roadtrip_planner_session_id`), so the sandbox is warm before the first question. Then do the four steps in [README.md](./README.md#four-things-to-do-with-it), in order. README step 2 demonstrates the vault and only makes sense once a real conversation exists. README step 3 is the `agent_with_overrides` model picker. README step 4 is the multi-agent review: ask for a full itinerary, since a one-fact question will not trigger it.

## Gotchas

### The cookie is input, so every route checks it

The session ID in the cookie goes straight into an API path, and the server's Anthropic credentials can read every session in the workspace. `ownedSession()` in `src/lib/client.ts` is why a pasted ID from another app gets a 403: the session has to resolve, belong to the planner agent in `claude-lock.json`, and still be live. The reviewer's agent ID is never accepted. Its threads live inside the planner's sessions and are not addressable from the browser.
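
The three conditions can be sketched as a fail-closed check. This models the rule in shell and is not the TypeScript in `src/lib/client.ts`: `lookup_session`, `owned_session`, the IDs, and the `live`/`archived` labels are all made up for illustration.

```bash
PLANNER_ID=planner-1   # hypothetical: the real value comes from claude-lock.json

# Hypothetical stand-in for the API lookup: prints "<agent id> <state>" or fails.
lookup_session() {
  case "$1" in
    trip-live) echo "planner-1 live" ;;
    trip-old)  echo "planner-1 archived" ;;
    other-app) echo "someone-else live" ;;
    *)         return 1 ;;
  esac
}

# Succeed only when all three conditions hold.
owned_session() {
  record=$(lookup_session "$1") || return 1         # 1. the session resolves
  [ "${record% *}" = "$PLANNER_ID" ] || return 1    # 2. it belongs to the planner
  [ "${record#* }" = live ]                         # 3. it is still live
}

for sid in trip-live trip-old other-app unknown; do
  if owned_session "$sid"; then echo "$sid: allowed"; else echo "$sid: 403"; fi
done
```

Only `trip-live` is allowed. Comparing against a single planner ID, rather than a list of known agents, is one simple way to keep the reviewer's ID out without a special case.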

### The IDs live in `claude-lock.json`, not `.env`

The app reads the planner, environment, and vault IDs from `claude-lock.json` (`src/lib/resources.ts`), which `ant apply` writes beside `package.json` when setup runs it from this directory. `CLAUDE_AGENT_ID` and its sibling variables in `.env`, `.env.local`, or your shell are used only when the lockfile has no matching entry, so IDs left over from an older copy of this app cannot override it and point the app at archived resources. Delete them anyway to avoid confusion.

The vendor keys do live in `.env`. Setup refuses one that contains quotes or spaces, because the key is interpolated into a YAML body.
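
Both rules are short enough to sketch. This is an illustration under stated assumptions, not the code in `src/lib/resources.ts` or `setup.sh`: `resolve_id` and `key_is_safe` are hypothetical helpers, and the lockfile shape is assumed from the `.resources[...].id` lookup used in the Provision section.

```bash
# Hypothetical helper: lockfile entry first, fallback value second.
# $1 = lockfile path, $2 = resource key, $3 = fallback (for example, an env var)
resolve_id() {
  # A missing file or missing entry yields an empty string.
  found=$(jq -r --arg k "$2" '.resources[$k].id // empty' "$1" 2>/dev/null || true)
  printf '%s\n' "${found:-$3}"
}

# Hypothetical helper: reject a key containing a single quote, double quote, or space.
key_is_safe() {
  case "$1" in
    *\'* | *\"* | *' '*) return 1 ;;
    *)                   return 0 ;;
  esac
}
```

For example, `resolve_id claude-lock.json ./agents/roadtrip-planner.md "${CLAUDE_AGENT_ID:-}"` prints the lockfile's planner ID when there is one and falls back to the variable otherwise.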

## Debugging

| symptom | cause | fix |
|---|---|---|
| `./agents/setup.sh` 404s on `/v1/environments` or `/v1/vaults` | org not enrolled in Managed Agents | request access, or switch orgs |
| `./agents/setup.sh` stops with 409 on the environment | environment names are unique per workspace, `quickstart-roadtrip-planner-env` already exists there (usually from an earlier run of this quickstart's old setup), and `ant apply` can't adopt it | change `name` in `environments/roadtrip-planner.yaml` and re-run, or archive the old environment in the Console first |
| `tsc` rejects `event_deltas`, `injection_location`, or the `lib/sessions/accumulate` import | installed SDK predates the 2026-07-01 Managed Agents update | upgrade `@anthropic-ai/sdk` |
| replies arrive whole, no token-by-token rendering | the org's streaming gate is closed (`event_deltas` is silently ignored when ungated), or an older SDK's stream parser drops the `event_start` / `event_delta` events it does not recognize | confirm the org is enrolled in the update, and upgrade `@anthropic-ai/sdk` |
| picking a model 400s with "Agent must be a non-empty Agent ID or agent_reference" (or the older "Extra inputs are not permitted") | the org's gate for `agent_with_overrides` is not open yet (a closed gate rejects the selector as an unknown agent shape) | use the default model until the org is enrolled in the update |
| picking a model 400s with `model must be one of: ...` | the request named a model that is not in `src/lib/models.ts` | add it to that list. The picker and the server check share it |
| picking a model 400s with `agent_field_not_overridable` | the selector carried a key that is not overridable (the gate is open, and only `model`, `system`, `tools`, `mcp_servers`, `skills` may be overridden) | only happens if you edited the `sessions.create` call in `src/app/api/session/route.ts`: remove the extra key |
| boot screen says `No agent ID` (or environment, vault) | no `claude-lock.json` beside `package.json`: setup has not run here, or its `ant apply` stopped partway | run `./agents/setup.sh` and read its output, restart `npm run dev` |
| `./agents/setup.sh` prints `refusing to apply` | a resource in `claude-lock.json` was changed, archived, or deleted in the Console | the plan says which and why; `ant apply --force agents environments vaults` overwrites the edit or creates a replacement, then re-run setup |
| the stream, chat, or stop button answers 403 | the cookie names a session this app's planner did not create, or one that was archived | reload. `/api/session` issues a fresh one |
| events arrive only in end-of-turn bursts | a proxy is buffering the SSE response | use `next dev` directly on localhost first |
| the rail shows `session.error` `model_overloaded_error`, then the turn ends with no reply | the API was overloaded and the session's retries ran out | send the message again, or pick another model for the next trip |
| answer cites no tool calls | the agent answered from priors | the prompt demands API evidence per claim. If you weakened it, restore `agents/roadtrip-planner.md` and re-run `./agents/setup.sh` |
| itinerary arrives with no review handoff (no thread events in the rail) | the question was small enough that the prompt's "skip the review" branch applied, or the planner's roster is empty | ask for a full multi-day itinerary. Check the roster with the `ant beta:agents retrieve` call in "2. Provision" above |
| `./agents/setup.sh` 400s creating the planner, naming `multiagent` | the org is not enrolled in the Managed Agents update that ships coordinator rosters | delete the `multiagent` block in `agents/roadtrip-planner.md` for a single-agent copy until the org is enrolled |
| every NPS call 403s with header injection on | the National Park Service key itself is bad | re-run the NPS curl in "1. Keys" above from your machine |
| `session.error` `credential_host_unreachable_error` | the credential allows a host the environment's networking does not | both `allowed_hosts` lists must name the vendor host |
| the chat resets to an empty trip after a teardown | the cookie pointed at an archived session, so a fresh one was created | expected: archived sessions cannot take another message |
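
The `credential_host_unreachable_error` row comes down to a set difference between the two `allowed_hosts` lists. A minimal sketch with the hosts pasted in by hand, assuming exact host names and no wildcard matching. `unreachable_hosts` is a hypothetical helper.

```bash
# Hypothetical helper: print each credential host the environment does not allow.
# $1 = the environment's hosts, space-separated; remaining args = the credential's hosts
unreachable_hosts() {
  env_hosts=$1
  shift
  for host in "$@"; do
    case " $env_hosts " in
      *" $host "*) ;;               # assumption: exact match, no wildcards
      *)           echo "$host" ;;
    esac
  done
}

# An environment that is missing the Windy host:
unreachable_hosts "developer.nps.gov" developer.nps.gov api.windy.com   # prints: api.windy.com
```

Empty output means the environment covers every host the credential names.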

## Reset

```bash
./agents/teardown.sh   # archive sessions, both agents, the vault with its credentials, the environment, then remove claude-lock.json
./agents/setup.sh      # provision a fresh copy
```

Teardown interrupts any session that is still running, waits up to 20 seconds for it to go idle, and archives it. It is safe to re-run: an entry stays in `claude-lock.json` only while its archive keeps failing. If a session will not archive, the planner's entry stays as well, because the next run finds the session by listing on the planner's ID. Teardown also archives the resources behind any IDs an earlier version of this quickstart left in `.env`, and removes those IDs.
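
The wait is bounded at 20 seconds. A minimal sketch of one way to write a bounded wait, not the real `teardown.sh`: `session_state`, `wait_for_idle`, the session names, the `idle`/`running` labels, and the one-second polling are this sketch's own.

```bash
# Hypothetical stand-in for the API call that reports a session's state.
session_state() {
  case "$1" in
    stuck-trip) echo running ;;
    *)          echo idle ;;
  esac
}

# Poll once per second, at most $2 times (default 20).
wait_for_idle() {
  tries=${2:-20}
  while [ "$tries" -gt 0 ]; do
    if [ "$(session_state "$1")" = idle ]; then return 0; fi
    sleep 1
    tries=$((tries - 1))
  done
  return 1
}

wait_for_idle finished-trip && echo "finished-trip: idle"
wait_for_idle stuck-trip 2 || echo "stuck-trip: still running"   # short limit for the demo
```

The bound keeps one stuck session from hanging the whole script.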
